AI Fluency
Learn what AI is good at, where it breaks down, and how to work with it effectively.
Start here
AI Fluency: Framework and foundations
Learn to collaborate with AI effectively, efficiently, ethically, and safely using the 4D framework: Delegation, Description, Discernment, and Diligence.
AI capabilities and limitations
Build an accurate mental model of what large language models can and cannot do: next-token prediction, knowledge, working memory, steerability, and context limits.
Building effective human-agent teams (beta)
Explore the benefits of moving from single-player to multiplayer AI and learn how to prepare your team for the shift.
Understand how AI behaves
The 4 Ds of AI Fluency — Behavioral Indicators
This tutorial lists all of the AI fluency behaviors cited in the Anthropic Education Report. Use it as a quick reference for what each behavior looks like, along with specific tactics you can try in your day-to-day work.
What happens when you talk to AI?
When you send a message to an AI, there's a moment where it appears to be “thinking.” But what's actually happening? This video walks you through what's going on under the hood.
Can you trust what AI tells you?
Ask an AI a question and the answer comes back confident, well-organized, maybe even cited. Can you trust it?
What does AI know about me?
People sometimes bring AI things they wouldn't broadcast, like medical questions, money worries, and emails they're nervous to send. So when you share those details, what does it actually know about you?
Why do AI models hallucinate?
Learn what AI researchers mean when they talk about hallucination in AI models, why it may occur, and tactics you can use to spot it in your conversations.
What is sycophancy in AI models?
Learn what AI researchers mean when they talk about sycophancy, when it's more likely to show up in conversations, and tactics you can use to steer AI toward the truth.
Why does bias exist in AI models?
Learn what bias is, why it may occur, and tactics you can use to spot bias in your AI conversations.
Writing an AI diligence statement
Create transparent, specific disclosures of AI use in your work.
Tokens: why some inputs cost more than others
Claude usage is measured in tokens. Whether you're monitoring a usage bill or wondering when a rate limit will kick in, tokens are the unit of measurement. Learn what a token is, predict how many a piece of text will use, and see how tokens encode meaning.
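To get a feel for predicting token counts, here is a minimal sketch. It uses about 2.5 characters per token, since 1M tokens is roughly 2.5M Unicode characters on Claude's current tokenizer; this is a rough ratio, not the tokenizer itself, and `estimate_tokens` and `CHARS_PER_TOKEN` are hypothetical names used only for illustration.

```python
import math

# About 2.5 characters per token: 1M tokens is roughly 2.5M Unicode characters
# on the current tokenizer. This is a rough ratio, not Claude's actual tokenizer.
CHARS_PER_TOKEN = 2.5


def estimate_tokens(text: str, chars_per_token: float = CHARS_PER_TOKEN) -> int:
    """Hypothetical helper: approximate a token count from character length."""
    # Round up so any non-empty text counts as at least one token.
    return math.ceil(len(text) / chars_per_token)


prompt = "Summarize this report in three bullet points."  # 45 characters
print(estimate_tokens(prompt))  # prints 18
```

Treat the result as a ballpark. Real counts depend on the tokenizer, so code, numbers, and non-English text can use a different number of tokens than English prose of the same length.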
How context affects Claude's performance and cost
Everything Claude knows about the world either was baked into the model during training or is part of the current context. Learn where Claude's answers come from, where you might be using more tokens than expected, and how to be intentional about the tradeoff between cost and quality.
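One way token use can exceed expectations is sketched here, assuming the full conversation history is processed as input on every turn, with no caching or trimming. The function `input_tokens_per_turn` is hypothetical, and all token counts are made-up numbers for illustration.

```python
def input_tokens_per_turn(
    starting_tokens: int, turns: list[tuple[int, int]]
) -> list[int]:
    """Hypothetical helper: input tokens processed on each turn.

    Assumption: the whole history is re-read each turn (no caching or trimming).
    Each turn is a pair of (message tokens, reply tokens).
    """
    context = starting_tokens  # instructions or documents provided up front
    per_turn = []
    for message_tokens, reply_tokens in turns:
        context += message_tokens  # the new message joins the context
        per_turn.append(context)   # this turn's input is the whole context
        context += reply_tokens    # the reply becomes history for later turns
    return per_turn


# Made-up numbers: 500 tokens up front, then three identical turns.
usage = input_tokens_per_turn(500, [(100, 300)] * 3)
print(usage)       # prints [600, 1000, 1400]
print(sum(usage))  # prints 3000
```

Under these assumptions, three messages totaling 300 tokens lead to 3,000 input tokens, because the earlier context is counted again on each turn.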
Anthropic Education Report: How people check Claude's work
We asked 129 Claude Academy participants what discernment looks like when they work with Claude. We found that checking Claude's work usually means verifying it against something external, that lack of domain expertise is the biggest barrier, and that errors caught too late spur new discernment habits.
Teach and facilitate
- Teaching AI Fluency (Course · 7 lessons · 1 quiz)
- AI Fluency for pK-12 Train the Trainer (Course · 4 lessons)
- Getting good at Claude: A research-backed curriculum (Tutorial · 6 min)
- Anthropic Education Report: The AI Fluency Index (Tutorial · 10 min)
- A discussion guide for the AI Fluency Index (Tutorial · 10 min)