Claude Code, the Claude API, and agents
Learn what Claude Code is, how it works, and the core workflows for real projects.
Run long, hands-off sessions you can trust.
Write skills that Claude Code follows when a task calls for them.
Split a big task across subagents that work in parallel.
Start from your first API call, even if you’ve only used Claude in chat.
Connect Claude to outside services with your own MCP server.
Use a small eval on your own data to test your prompts and choose a model.
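
To make the small eval concrete, here is a minimal sketch that scores every prompt and model pairing on a few labeled cases, assuming exact-match grading is enough for the task. The tickets, labels, prompt templates, and function names are all hypothetical, and the two "models" are local stubs standing in for real Claude API calls.

```python
from typing import Callable

# Assumption: a "model" is any function that maps a prompt to a reply.
Model = Callable[[str], str]

# Hypothetical labeled cases; replace these with examples from your own data.
CASES = [
    ("The refund never arrived.", "billing"),
    ("The app crashes on login.", "bug"),
    ("I was charged twice.", "billing"),
]

# Hypothetical prompt templates to compare.
PROMPTS = {
    "short": "Label this ticket as billing or bug: {ticket}",
    "role": "You triage support tickets. Reply with one word, billing or bug.\n\n{ticket}",
}


def always_bug(prompt: str) -> str:
    """Hypothetical stub baseline that ignores its input."""
    return "bug"


def keyword_stub(prompt: str) -> str:
    """Hypothetical stub that looks for two billing keywords in the prompt."""
    text = prompt.lower()
    return "billing" if "refund" in text or "charged" in text else "bug"


# Stand-ins for real model calls.
MODELS: dict[str, Model] = {"always_bug": always_bug, "keyword_stub": keyword_stub}


def accuracy(model: Model, template: str, cases: list[tuple[str, str]]) -> float:
    """Return the fraction of cases where the normalized reply equals the label."""
    hits = sum(
        model(template.format(ticket=ticket)).strip().lower() == label
        for ticket, label in cases
    )
    return hits / len(cases)


# Score every (prompt, model) pair on the same cases.
scores = {
    (prompt_name, model_name): accuracy(model, template, CASES)
    for prompt_name, template in PROMPTS.items()
    for model_name, model in MODELS.items()
}

# On a tie, max() keeps the first pair it encounters.
best = max(scores, key=scores.get)

for (prompt_name, model_name), score in scores.items():
    print(f"{prompt_name} + {model_name}: {score:.2f}")
print("best:", best)
```

These stubs do not react to prompt wording, so both templates score the same here. To compare real prompts and models, swap each stub for a function that sends the prompt to the API and returns the reply text, and use more than three cases so a single answer does not decide the result.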