Set up your everyday tools
Work in a spreadsheet with Claude, or make a slide deck. Pick one:
Hand off a whole task
Try it on something real. Pick one: