Claude for personal use
Make Claude part of how you think, learn, and get things done, starting from your very first conversation.
Start here
Claude 101
Collaborate with Claude on work you care about, from your first message to a result you're ready to share.
Getting started with Claude
Learn what Claude can do, how to write your first prompt, and how to set up a task with your own files and tools.
Explore what Claude can do for you
New to Claude? Start here. Tell Claude your role and get a personalized guide to the capabilities that matter for your work.
Build your AI fluency
AI Fluency: Framework and foundations
Learn to collaborate with AI effectively, efficiently, ethically, and safely using the 4D framework: Delegation, Description, Discernment, and Diligence.
AI capabilities and limitations
Build an accurate mental model of what large language models can and cannot do, covering next-token prediction, knowledge, working memory, steerability, and context limits.