Collaborating with AI
Learn the AI Fluency framework for collaborating with AI safely and effectively.
Start here
AI Fluency: Framework and foundations
Learn to collaborate with AI effectively, efficiently, ethically, and safely using the 4D framework: Delegation, Description, Discernment, and Diligence.
The 4 Ds of AI Fluency — Behavioral Indicators
This tutorial lists all of the AI fluency behaviors cited in the Anthropic Education Report. Use it as a quick reference for what each behavior looks like and for specific tactics you can try in your day-to-day work.
Writing an AI diligence statement
Create transparent, specific disclosures of AI use in your work.
Anthropic Education Reports
Anthropic Education Report: The AI Fluency Index
Anthropic's AI Fluency Index measures 11 observable behaviors across thousands of Claude.ai conversations to understand how people develop AI collaboration skills.
Anthropic Education Report: How people check Claude's work
We asked 129 Claude Academy participants what discernment looks like when they work with Claude. We found that checking Claude's work usually means verifying it against something external, that a lack of domain expertise is the biggest barrier, and that errors caught too late spur new discernment habits.
Anthropic Education Report: How university students use Claude
A look at how university students bring Claude into their academic work, drawn from real conversations rather than surveys.
Anthropic Education Report: How educators use Claude
Research on 74,000 educator conversations shows how faculty use Claude for teaching, research, and building learning tools.