Claude for higher education
Build AI fluency across your campus with courses, guides, and workflows for faculty, students, researchers, and the teams bringing Claude to their institutions.
Start here
AI Fluency for educators
Helps faculty, instructional designers, and education leaders apply the 4D AI Fluency framework to course design, learning materials, and teaching practice.
Course · 4 lessons · 1 quiz · 1.5 hr
AI Fluency for students
Helps students build AI fluency skills for learning, career planning, and academic success through responsible AI collaboration. Applies the 4D framework (delegation, description, discernment, diligence) to student life.
Course · 5 lessons · 1 quiz · 3 hr
Claude 101
Learn to use Claude for everyday work, from your first conversation and effective prompting to projects, artifacts, skills, and connected tools.
Course · 13 lessons · 1 quiz · 2.5 hr