How AI works
Learn how AI models work.
Learning the basics
What happens when you talk to AI?
When you send a message to an AI, there's a moment when it appears to be “thinking.” But what's actually happening? This video walks you through what goes on under the hood.
Can you trust what AI tells you?
Ask an AI a question and the answer comes back confident, well-organized, maybe even cited. Can you trust it?
What does AI know about me?
People sometimes bring AI things they wouldn't broadcast, like medical questions, money worries, and emails they're nervous to send. So when you share those details, what does the AI actually know about you?
Capabilities and limitations
AI capabilities and limitations
Build an accurate mental model of what large language models can and cannot do: next-token prediction, knowledge, working memory, steerability, and context limits.
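To get a feel for next-token prediction, here is a minimal sketch that swaps the neural network for a simple bigram (word-pair) counter. Real models are far more sophisticated, but the loop is similar in spirit: pick a likely next token, append it, and repeat. The tiny corpus, the word-level "tokens," and the function names `train_bigrams` and `generate` are all assumptions made for illustration.

```python
from collections import Counter, defaultdict


def train_bigrams(tokens):
    """Hypothetical helper: count which token follows each token."""
    counts = defaultdict(Counter)
    for current, following in zip(tokens, tokens[1:]):
        counts[current][following] += 1
    return counts


def generate(counts, prompt, max_new_tokens):
    """Hypothetical helper: repeatedly append the most frequent next token."""
    output = list(prompt)
    for _ in range(max_new_tokens):
        # This toy model only looks at the last token: a one-token context.
        candidates = counts.get(output[-1])
        if not candidates:
            break  # No continuation was seen for this token in training.
        output.append(candidates.most_common(1)[0][0])
    return output


# Assumed toy corpus; whole words stand in for real subword tokens.
corpus = "the cat sat on the mat and the cat sat down".split()
model = train_bigrams(corpus)
print(" ".join(generate(model, ["on"], 3)))  # on the cat sat
```

The phrase "on the cat" never appears in the corpus. Each step was locally likely, yet the result is not backed by the training text, and the one-token context means the toy model forgets everything earlier in the sentence.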
The 4 Properties of AI
This tutorial covers all 4 properties of AI. Use it as a quick reference for understanding what makes AI capable in some situations and limited in others.
Why do AI models hallucinate?
Learn what AI researchers mean when they talk about hallucination in AI models, why it may occur, and tactics you can use to spot it in your conversations.
What is sycophancy in AI models?
Learn what AI researchers mean when they talk about sycophancy, when it's more likely to show up in conversations, and tactics you can use to steer AI toward the truth.
Why does bias exist in AI models?
Learn what bias is, why it may occur, and tactics you can use to spot bias in your AI conversations.
Going deeper
Tokens: why some inputs cost more than others
Claude usage is measured in tokens. Whether you're monitoring a usage bill or wondering when a rate limit will kick in, tokens are what gets counted. Learn what a token is, how to predict the number a piece of text will use, and how tokens encode meaning.
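As a rough way to predict token use, here is a minimal sketch based on a characters-per-token ratio. It is a heuristic, not Claude's tokenizer: on the current tokenizer, 1M tokens is roughly 2.5M Unicode characters, or about 2.5 characters per token. The function names `estimate_tokens` and `estimate_cost` are for illustration.

```python
import math


def estimate_tokens(text, chars_per_token=2.5):
    """Hypothetical heuristic: character count divided by an average ratio."""
    return math.ceil(len(text) / chars_per_token)


def estimate_cost(tokens, price_per_million):
    """Hypothetical helper: cost for a price quoted per million tokens."""
    return tokens * price_per_million / 1_000_000


text = "Tokens are the unit of measurement."  # 35 characters

# Rough ratio for the current tokenizer.
print(estimate_tokens(text))  # 14

# Claude Sonnet 5.6 base input price: $2 per million tokens.
print(estimate_cost(500_000, price_per_million=2.0))  # 1.0
```

Two inputs of the same length can cost different amounts if one breaks into more tokens. An estimate like this is fine for ballpark planning, while exact counts depend on the model's own tokenizer.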
How context affects Claude's performance and cost
Everything Claude knows about the world either was baked into the model during training or is part of the current context. Learn where Claude's answers come from, where you might be using more tokens than expected, and how to be intentional about the tradeoff between cost and quality.
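One place tokens can add up unexpectedly is a long conversation. Here is a minimal sketch, assuming the earlier messages are sent again as input on every turn and ignoring any caching discounts. The message sizes, the function name `total_input_tokens`, and the `keep_last` trimming option are hypothetical and chosen only to show the arithmetic.

```python
def total_input_tokens(turns, system=500, user=100, reply=300, keep_last=None):
    """Hypothetical model: sum the input tokens sent across a conversation.

    Assumes fixed message sizes and that history is resent on every turn.
    keep_last limits how many past exchanges are kept (None keeps them all).
    """
    total = 0
    for past_exchanges in range(turns):
        kept = past_exchanges
        if keep_last is not None:
            kept = min(past_exchanges, keep_last)
        # Input = instructions + retained history + the new user message.
        total += system + kept * (user + reply) + user
    return total


print(total_input_tokens(10))               # 24000 with the full history
print(total_input_tokens(10, keep_last=2))  # 12800 with only 2 exchanges kept
```

With the full history, total input grows roughly with the square of the number of turns. Trimming keeps the growth linear, but anything dropped from the context is no longer available to the model, which is the tradeoff between cost and quality in miniature.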