Building effective human-agent teams
Learn how people and AI agents work together as one team, hear from companies already doing it, and get started with Claude Tag or build your own agent.
How human-agent teams work
Building effective human-agent teams (beta)
Explore the benefits of moving from single-player AI (one person working with AI alone) to multiplayer AI (people and agents working as one team), and learn how to prepare your team for the shift.
Building AI-fluent organizations
Three levers drive organizational transformation with AI: the mindsets people hold, the AI-related skills they can apply to complex tasks, and the access they have to AI. For leaders building a culture of AI fluency, these levers work as one system.
Insights from companies building human-agent teams
Lessons from Anthropic on building effective human-agent teams
How work with AI is moving from single-player to multiplayer, with examples from Anthropic's own teams.
Turning conversation into knowledge: how Slack builds human-agent teams
A conversation with Jaime DeLanghe, Chief Product Officer at Slack.
Build a human-agent team with Claude Tag
Best practices for using Claude Tag
How to work with Claude Tag across your org: setting up the places where it has context, writing tasks it can carry out well, and moving from one-off requests to work it runs on its own.
Tasks to try with Claude Tag in your workspace
A catalog of tasks to hand to Claude Tag once it's in your workspace, each with the prompt that starts it and the result that comes back.
Hand Claude Tag your first task
Check that Claude Tag has been added to your Slack channel, then send it your first message.
Build your own multiplayer agent
What is Claude Managed Agents?
Claude Managed Agents is a suite of APIs for building production-ready agents. You define the tools, environments, and success criteria.
Get started with Claude Managed Agents
For developers: create your first autonomous agent with the Claude API.