Claude for K-12
Support the craft behind great teaching. Courses, guides, and classroom workflows for K-12 teachers, coaches, and district teams.
Start here
AI Fluency for pK-12 educators
Helps pK-12 educators build practical AI fluency through the 4D Framework so they can support student learning while staying true to their mission and values. Created in partnership with Teach For America.
Course · 10 lessons · 1 quiz · 3 hr
AI Fluency for pK-12 Train the Trainer
Prepares pK-12 educators to lead AI fluency training for their colleagues, with a ready-to-run workshop kit that is grounded in the 4D Framework and stays true to educators' mission and values.
Course · 4 lessons · 45 min
Claude for Teachers in action
See an elementary school teacher use Claude for Teachers to reflect on each day's lesson and plan tomorrow's, on a schedule she sets.
Tutorial