Claude for nonprofits
Make a small team go further. Courses, guides, and workflows for nonprofit staff and admins, from grant research and donor outreach to impact reports, volunteer programs, and setting up Claude for your organization.
Start here
Getting started with Claude for nonprofits
Learn how to access Claude's nonprofit pricing, connect to fundraising and donor management tools, and get your team started.
Claude for nonprofits partnership guide for all users
A self-paced guide to help nonprofit staff build confidence with Claude and discover practical applications for their role.
AI Fluency for nonprofits
Build practical AI collaboration skills for nonprofit work using the 4D Framework: Delegation, Description, Discernment, and Diligence. Learn to apply it to research, writing, data analysis, and organization-wide AI adoption while staying true to your mission and values.
See Claude for Nonprofits in action
Teach Claude where your nonprofit keeps everything
Tell Claude where things live, once. An operations lead who is new to Claude asks it to learn where her organization keeps everything.
Find funders and report on grants with Claude for Nonprofits
Create a voice guide and a map of where your records are kept, then follow a nonprofit as it finds funders and drafts a grant report. At each step, you ask Claude for research or a first draft based on your organization's documents, then review the result before using it.
Plan a year-end campaign with Claude
A year-end campaign on five hours a week. An operations lead at an organization with no marketing staff has a year-end campaign to plan.
Hire and onboard a new team member with Claude
From open role to first 90 days. An operations manager has an open seat for a development associate.
Check your AI use policy with Claude
“Can I put our donor list into Claude?” A development associate has thank-you letters to write and takes care with donor information, so she asks before connecting any tools or sharing the list.
Work smarter with Claude
- Fundraising and development
- Programs and volunteers
- Measurement and evaluation
- Finance, strategy, and governance
- Communications and marketing
Connect your nonprofit tools
For admins: set up your organization
- Claude for Nonprofits: Data handling and your AI use policy (Tutorial, 25 min)
- Claude Enterprise Administrator Guide (Tutorial, 20 min)
- Generate an AI policy (Use case, 15 min)
- Claude Cowork Enterprise Admin Guide (Tutorial, 20 min)
- Scaling workflows with Claude at your organization (Tutorial, 15 min)
Webinars
- Claude for nonprofits: an admin's guide to data handling and AI policy (claude.com)
- Claude for nonprofits: a staff guide to making Claude useful on day one (claude.com)
- Claude for nonprofits: moving your workflow beyond chat (claude.com)
- Claude IT setup for nonprofits (claude.com)