Claude for small business
Every day, millions of small businesses use AI to manage finances, develop marketing materials, and ultimately provide the essential goods and services that their customers and communities depend on. These resources are designed to help you get the most out of AI for your business.
Start here
AI Fluency for small businesses
Build practical AI collaboration skills as a small business owner or staff member using the 4D Framework: Delegation, Description, Discernment, and Diligence. Apply the framework to everyday business tasks like research, customer data handling, and operations while staying true to your mission and values.
How to install and use the Claude for Small Business plugin
Install the plugin, see what's in it, customize it for your business, and run your first task. By the end, you'll have the plugin tailored to your business and a first task already done.
Using Claude for your small business
Walk through three workflows from the Small Business plugin (plan payroll, close the month, and get a Monday brief) and see what Claude does at each step.
Build your AI foundations
Work smarter with Claude
- Getting started with Claude (Tutorial, 5 min)
- Get started in Claude Cowork in three steps (Tutorial, 4 min)
- Choosing between Claude Cowork or Chat (Tutorial, 5 min)
- Choosing a Claude model for knowledge workers (Tutorial, 7 min)
- Getting started with connectors (Tutorial, 4 min)
- Intro to Projects (Tutorial, 7 min)