Move your organization to unified Claude

Unified Claude brings chat and Cowork together in one experience. Four stages take Enterprise Owners, admins and security teams from first read to full rollout.

1. Understand the change

See what changes for your members, then share those changes with IT, security and procurement.

2. Review security

Send the guide to your security reviewer and agree on a decision date.

3. Set up and pilot

Agree on your settings and spend, then start with a small pilot.

4. Roll out to everyone

Tell your members what changes and give them a first task to try.
